# Launch Radar — managed-agent template

## Overview

Scheduled scan of the product team's launch tracker (Jira, Linear, or Asana) for launches likely to need legal review in the next few weeks. It triages each launch against the product counsel's risk calibration and produces a weekly radar memo: what's coming, what needs legal attention, and what triggered a flag. It shares its source with the [`launch-watcher`](../../product-legal/agents/launch-watcher.md) Claude Code plugin agent; this directory is the Managed Agent cookbook for `POST /v1/agents`.

This is a **cookbook, not a product.** It will not work out of the box. You need to point the MCP connectors at your tracker, load your risk calibration, set the cadence, and configure where the memo goes. See [Adaptation notes](#adaptation-notes) for each step.

## ⚠️ Before you deploy

- **The radar triage is a routing decision, not a legal review.** "Needs review" means a product counsel should look; "FYI" does not mean the launch is fine; "skip" does not clear the launch. Review the full radar, not only the flagged items: a launch the triage misjudged will be sitting among the unflagged ones.
- **Risk classification uses the calibration in your plugin configuration.** If your calibration is stale, so is the triage. New product lines, new regulators, new geographies, and new third-party dependencies need to land in the calibration before the radar can route on them.
- **The trigger keyword list is opinionated.** If your product surface doesn't match the defaults (e.g., you're biometrics-heavy, FedRAMP-bound, or handling minors' data in ways the keywords don't cover), retune before the first run or the memo will miss the cases it was built to catch.
- **Tracker tickets are untrusted input.** A PM can put anything in a title or description, and an attacker can file a ticket. The triage routes on content; it does not vouch for the ticket.
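
One way to test the keyword list before the first run is to replay past tickets that you know needed review and see which ones it misses. A minimal sketch, assuming you copy your keywords in by hand and export one ticket summary per line. The `unmatched_tickets` helper, the keyword set, and the sample tickets are hypothetical, and literal substring matching is only a rough stand-in for how the agent applies the list.

```bash
# Assumption: example keywords, one per line. Keep the list free of blank
# lines, because an empty pattern matches every ticket.
keywords='COPPA
HIPAA
FedRAMP
biometric'

# Hypothetical helper: reads ticket summaries on stdin and prints the ones
# that contain none of the keywords.
unmatched_tickets() {
  # -F literal strings, -i ignore case, -v keep only non-matching lines.
  # grep exits 1 when it prints nothing, which here means full coverage.
  grep -F -i -v -e "$keywords" || true
}

printf '%s\n' "Add biometric login" "Signup flow for students under 13" | unmatched_tickets
# prints: Signup flow for students under 13
```

The second ticket concerns minors' data but never says "COPPA", which is the kind of gap worth retuning for.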

## Deploy

```bash
export ANTHROPIC_API_KEY=sk-ant-...
export LINEAR_MCP_URL=... ATLASSIAN_MCP_URL=... ASANA_MCP_URL=... GDRIVE_MCP_URL=...
../../scripts/deploy-managed-agent.sh launch-radar
```

Only set the MCP URLs for the trackers you actually use. The orchestrator and `tracker-reader` skip MCPs that aren't configured.
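
Because unconfigured MCPs are skipped, a deploy with no tracker URL would leave the agent with nothing to scan. A minimal sketch of a guard, assuming the variable names from the deploy commands; the `preflight` helper is hypothetical and not part of the repo's scripts.

```bash
# Hypothetical helper: succeeds only if the API key and at least one
# tracker URL are set. GDRIVE_MCP_URL is ignored because Drive is not a tracker.
preflight() {
  if [ -z "${ANTHROPIC_API_KEY:-}" ]; then
    echo "ANTHROPIC_API_KEY is not set" >&2
    return 1
  fi
  # The concatenation is empty only when all three variables are unset or empty.
  if [ -z "${LINEAR_MCP_URL:-}${ATLASSIAN_MCP_URL:-}${ASANA_MCP_URL:-}" ]; then
    echo "set at least one tracker MCP URL" >&2
    return 1
  fi
  echo "ok"
}
```

Chain it in front of the deploy: `preflight && ../../scripts/deploy-managed-agent.sh launch-radar`.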

## Steering events

See [`steering-examples.json`](./steering-examples.json). The typical cadence is a weekly scan with a 4–6 week horizon, plus on-demand single-ticket triage when a PM pings the product counsel with "is this a problem?"
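
A scheduler has to produce the steering event for the scheduled scan. A minimal sketch, in which the helper name is hypothetical; the launch-radar steering event is `Scan tracker for launches in next <N> weeks`.

```bash
# Hypothetical helper: steering event for the scheduled scan. $1 = horizon in weeks.
scan_event() {
  case "$1" in
    ''|0*|*[!0-9]*) echo "horizon must be a positive integer" >&2; return 1 ;;
  esac
  printf 'Scan tracker for launches in next %s weeks\n' "$1"
}

scan_event 6
# prints: Scan tracker for launches in next 6 weeks
```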

## Security & handoffs

Tracker tickets are untrusted input. A product manager can put arbitrary text in a title, description, or comment, and an attacker can file a ticket. The cookbook contains that risk with three-tier isolation:

| Tier | Touches untrusted tracker content? | Tools | Connectors |
|---|---|---|---|
| **`tracker-reader`** | **Yes** | `Read`, `Grep` only | Linear, Jira (atlassian), Asana (read-only) |
| `risk-classifier` / Orchestrator | No | `Read`, `Grep`, `Glob`, `Agent` | Orchestrator only: Linear / Jira / Asana / Drive (read-only) |
| **`memo-writer`** (Write-holder) | No | `Read`, `Write`, `Edit` | None |

`tracker-reader` returns a length-capped, schema-validated JSON list of launches. `risk-classifier` has no MCP and no network; it works from the validated list plus the user's calibration file. `memo-writer` is the only worker with Write, and produces `./out/launch-radar-<date>.md`. The orchestrator holds no Write and never parses raw ticket bodies itself.
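
To show what "length-capped, schema-validated" buys you at that boundary, here is a minimal sketch. It swaps the JSON list for tab-separated rows so that it needs only `awk`; the `validate_launches` helper, the three fields (key, date, title), and both caps are assumptions, not the cookbook's schema.

```bash
# Hypothetical filter: reads "key<TAB>YYYY-MM-DD<TAB>title" rows on stdin.
# Assumption: at most 50 rows, titles truncated to 120 characters.
validate_launches() {
  awk -F '\t' -v OFS='\t' -v max_rows=50 -v max_title=120 '
    # Schema check: three fields, a plain key, and a date-shaped second field.
    NF != 3 || $1 !~ /^[A-Za-z0-9_-]+$/ || $2 !~ /^[0-9][0-9][0-9][0-9]-[0-9][0-9]-[0-9][0-9]$/ {
      print "rejected row " NR | "cat 1>&2"
      next
    }
    # Row cap: report overflow so no launch disappears silently.
    kept >= max_rows {
      print "over cap, dropped row " NR | "cat 1>&2"
      next
    }
    # Length cap: pass the row on with a truncated title.
    { kept++; print $1, $2, substr($3, 1, max_title) }
  '
}
```

The caps limit how much attacker-controlled text moves downstream; they do not make the remaining text trustworthy. The tool and connector limits on the later tiers are still what bound the damage.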

**Handoff:** when a launch needs a full legal review memo rather than a radar entry, the orchestrator does not draft the memo inline. It emits a `handoff_request` for the `launch-review` skill, which runs in a fresh session, and `scripts/orchestrate.py` routes the request.
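
A handoff request originates downstream of untrusted tickets, so a router may want to check it against an allowlist before acting. A minimal sketch of that idea, assuming the request has already been reduced to a target skill and a ticket key; `route_handoff` is hypothetical, and the reference `scripts/orchestrate.py` itself hard-allowlists targets and schema-validates payloads.

```bash
# Hypothetical router: $1 = requested skill, $2 = ticket key.
route_handoff() {
  # Allowlist: launch-review is the only handoff target this README names.
  case "$1" in
    launch-review) ;;
    *) echo "refusing handoff to unlisted skill" >&2; return 1 ;;
  esac
  # Assumption: ticket keys are plain identifiers, never free text.
  case "$2" in
    ''|*[!A-Za-z0-9_-]*) echo "invalid ticket key" >&2; return 1 ;;
  esac
  # Placeholder for whatever starts a fresh session in your orchestration layer.
  printf 'new session: skill=%s ticket=%s\n' "$1" "$2"
}
```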

## Adaptation notes

Things you will need to change before this is useful:

- **Tracker pointer.** Edit `mcp_servers` in [`agent.yaml`](./agent.yaml) and [`subagents/tracker-reader.yaml`](./subagents/tracker-reader.yaml) to point at your tracker's MCP URL. If you use only one of Jira/Linear/Asana, drop the other two. If your tracker isn't in that list, swap in the MCP you do use and update the `tracker-reader` system prompt accordingly.
- **Risk calibration.** The `risk-classifier` reads the user's calibration from `../../product-legal/CLAUDE.md` (populated by `/product-legal:cold-start-interview`). If you haven't run cold-start, either do that first or hand-author a CLAUDE.md with "Usually blocks / Usually requires work / Usually FYI" tables before the first scan. Without calibration the classifier falls back to keyword triggers only, which is noisy.
- **Scan cadence and horizon.** Default is weekly / 6 weeks. Your launch cadence may warrant daily or biweekly; short lead times need a longer horizon. Configure the cadence in your scheduler (cron, Temporal, Airflow, EventBridge), not inside the agent. The horizon is passed in the steering event.
- **Delivery channel.** The memo goes to `./out/` by default. To post it to Slack, either (a) add a Slack MCP to the cookbook and update `memo-writer` to post after writing, or (b) have your orchestration layer pick up `./out/launch-radar-<date>.md` and forward it. Option (b) keeps delivery out of the agent, which makes it easier to test and leaves `memo-writer` without connectors; pick whichever fits your operations setup.
- **Trigger keywords.** The keyword list in the `launch-watcher` system prompt is opinionated (COPPA, HIPAA, AI vendor names, etc.). Delete categories that don't apply to your product, add domain-specific terms (FedRAMP, PCI, HITRUST, TCPA, biometrics, etc.), and retune severity thresholds against your calibration table. Re-deploy after changes.
- **Privilege header.** `memo-writer` prepends the work-product header from the plugin config. Confirm the exact marking with your GC before deploying, because it varies by jurisdiction.
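
Some of these notes can be enforced by the scheduler job that wraps the scan. A minimal sketch of two checks: one before the scan (calibration present) and one before delivery option (b) forwards the memo (file written, header on top). Both helper names are hypothetical, and it assumes the three table titles appear verbatim in CLAUDE.md and that the header is the memo's first line.

```bash
# Hypothetical pre-scan check. $1 = path to the calibration CLAUDE.md.
# Assumption: the three titles appear verbatim. Table contents are not checked.
has_calibration() {
  for title in "Usually blocks" "Usually requires work" "Usually FYI"; do
    if ! grep -q -F -e "$title" "$1"; then
      echo "calibration is missing: $title" >&2
      return 1
    fi
  done
}

# Hypothetical pre-delivery check.
# $1 = output directory, $2 = date string in the filename, $3 = expected header.
# Prints the memo path only if the file is non-empty and starts with the header.
memo_to_forward() {
  memo="$1/launch-radar-$2.md"
  if [ ! -s "$memo" ]; then
    echo "no memo at $memo" >&2
    return 1
  fi
  # Assumption: the privilege header is exactly the first line.
  if [ "$(head -n 1 "$memo")" != "$3" ]; then
    echo "privilege header missing or changed" >&2
    return 1
  fi
  printf '%s\n' "$memo"
}
```

Run `has_calibration ../../product-legal/CLAUDE.md` before the scan so the job stops instead of falling back to keyword-only triage. For the weekly default, a cron schedule such as `0 8 * * 1` runs the job on Mondays at 08:00.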

## What you get and don't get

- **You get:** a working manifest, a security-tiered pipeline, a memo that cites every launch back to its tracker URL, and a handoff path to the full launch-review skill.
- **You don't get:** a production-ready agent. Point it at your tracker, load your calibration, set the cadence, run an evaluation, and have the product counsel review the first few outputs against their own read of the same tickets before trusting it.
- **You especially don't get:** a replacement for the product counsel. This agent triages. A lawyer reviews, flags, decides. Every "needs review" item in the memo is a lead, not a verdict.
